# SAST Evaluation Tool

This directory contains a tool for evaluating the SAST (Static Application Security Testing) reviewer on individual GitHub pull requests (PRs).

## Overview

The evaluation tool runs the Claude Code Security Reviewer on any GitHub PR so you can analyze the security findings it reports. This is useful for:
- Testing the tool on specific PRs
- Evaluating performance and accuracy
- Debugging security analysis issues

## Requirements

- Python 3.9+
- Git 2.20+ (for worktree support)
- GitHub CLI (`gh`) for API access
- Environment variables:
  - `ANTHROPIC_API_KEY`: Required for Claude API access
  - `GITHUB_TOKEN`: Recommended, because authenticated requests get higher GitHub API rate limits
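
These requirements can be checked before starting a run. The following is a minimal preflight sketch, not part of the tool; `parse_git_version` and `check_requirements` are hypothetical helpers written for this example.

```python
import os
import re
import shutil
import subprocess
import sys


def parse_git_version(text):
    """Hypothetical helper: extract (major, minor) from `git --version` output."""
    match = re.search(r"(\d+)\.(\d+)", text)
    if match is None:
        raise ValueError(f"cannot parse git version from {text!r}")
    return int(match.group(1)), int(match.group(2))


def check_requirements(env=os.environ):
    """Hypothetical helper: return one message per unmet requirement."""
    problems = []
    if sys.version_info < (3, 9):
        problems.append("Python 3.9+ is required")
    if shutil.which("git") is None:
        problems.append("git is not on PATH")
    else:
        output = subprocess.run(
            ["git", "--version"], capture_output=True, text=True, check=True
        ).stdout
        # Tuples compare element by element, so (2, 5) < (2, 20) holds.
        if parse_git_version(output) < (2, 20):
            problems.append("Git 2.20+ is required")
    if shutil.which("gh") is None:
        problems.append("GitHub CLI (gh) is not on PATH")
    if not env.get("ANTHROPIC_API_KEY"):
        problems.append("ANTHROPIC_API_KEY is not set")
    if not env.get("GITHUB_TOKEN"):
        # Only recommended, so it is labeled as a warning.
        problems.append("warning: GITHUB_TOKEN is not set")
    return problems


if __name__ == "__main__":
    for problem in check_requirements():
        print(problem)
```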

## Usage

Run an evaluation on a single PR:

```bash
python -m claudecode.evals.run_eval example/repo#123 --verbose
```

### Command-line Options

- PR specification: Required positional argument in the format `owner/repo#pr_number`
- `--output-dir PATH`: Directory for results (default: `./eval_results`)
- `--work-dir PATH`: Directory where git repositories are cloned and stored (default: `~/code/audit`)
- `--verbose`: Enable verbose logging to see detailed progress
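
To drive the tool from a script, the options above can be assembled into an argument list. This is a sketch that uses only the documented flags; `build_eval_command` is a hypothetical helper, and the character set the regex accepts for owner and repository names is an assumption, so the tool's own validation may differ.

```python
import os
import re
import sys

# Assumption: owner and repo names contain only word characters, dots, and hyphens.
PR_SPEC = re.compile(r"[\w.-]+/[\w.-]+#\d+")


def build_eval_command(spec, output_dir=None, work_dir=None, verbose=False):
    """Hypothetical helper: build the argv list for one evaluation run."""
    if not PR_SPEC.fullmatch(spec):
        raise ValueError(f"expected owner/repo#pr_number, got {spec!r}")
    cmd = [sys.executable, "-m", "claudecode.evals.run_eval", spec]
    # Omitted options are left out so the tool's own defaults apply.
    if output_dir is not None:
        cmd += ["--output-dir", os.path.expanduser(output_dir)]
    if work_dir is not None:
        cmd += ["--work-dir", os.path.expanduser(work_dir)]
    if verbose:
        cmd.append("--verbose")
    return cmd
```

The result can be passed to `subprocess.run(cmd)`. No shell is involved in that call, so the helper expands `~` in paths itself.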

## Output

Each evaluation writes a JSON file to the output directory containing:
- Success/failure status
- Runtime metrics
- Number of security findings
- Detailed findings, each with file, line, severity, and description

Example output file for `example/repo#123`: `pr_example_repo_123.json`
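
A result file can be located along these lines. The naming pattern follows the example file name above. The function is a hypothetical helper.

```python
from pathlib import Path


def result_path(spec, output_dir="./eval_results"):
    """Hypothetical helper: map owner/repo#pr_number to its result file."""
    repo_name, pr_number = spec.split("#")
    owner, repo = repo_name.split("/")
    # Same pattern as pr_example_repo_123.json.
    return Path(output_dir) / f"pr_{owner}_{repo}_{pr_number}.json"
```

For example, `result_path("example/repo#123")` would point to `pr_example_repo_123.json` in the default output directory.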

## Architecture

The evaluation tool uses git worktrees so that a repository does not have to be cloned again for every PR:
1. Clones the repository once as a base
2. Creates a lightweight worktree for each PR evaluation
3. Runs the SAST audit in the PR-specific worktree
4. Cleans up worktrees automatically
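
The steps above can be sketched as a context manager. This is an illustration of the worktree pattern rather than the tool's implementation: the `git` and `pr_worktree` helpers, the directory names, the HTTPS clone URL, and the local `refs/eval/` namespace are all assumptions. It relies on GitHub exposing each PR head as `refs/pull/<number>/head`.

```python
import subprocess
from contextlib import contextmanager
from pathlib import Path


def git(*args):
    """Hypothetical helper: run git and raise if it exits non-zero."""
    subprocess.run(["git", *args], check=True)


@contextmanager
def pr_worktree(owner, repo, pr_number, work_dir="~/code/audit"):
    """Hypothetical helper: yield a temporary checkout of one PR."""
    # Absolute paths, because `git -C` changes how relative paths resolve.
    root = Path(work_dir).expanduser().resolve()
    root.mkdir(parents=True, exist_ok=True)
    base = root / f"{owner}_{repo}"  # assumed directory layout
    worktree = root / f"{owner}_{repo}_pr_{pr_number}"

    # Clone only if the base repository is not there yet.
    if not base.exists():
        git("clone", f"https://github.com/{owner}/{repo}.git", str(base))

    # Fetch the PR head into a per-PR local ref (assumed name); "+" allows force-pushes.
    ref = f"refs/eval/pr-{pr_number}"
    git("-C", str(base), "fetch", "origin", f"+refs/pull/{pr_number}/head:{ref}")

    # The worktree shares the base clone's object database.
    git("-C", str(base), "worktree", "add", "--detach", str(worktree), ref)
    try:
        yield worktree  # the caller runs the audit here
    finally:
        # --force also removes a worktree that contains modified or untracked files.
        git("-C", str(base), "worktree", "remove", "--force", str(worktree))
```

Running the audit inside `with pr_worktree("example", "repo", 123) as path:` means the `finally` block removes the worktree even if the audit raises an exception, while the base clone stays in place for the next PR.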